# Connectors directory
Source: https://claude.com/docs/connectors/directory

Browse verified and community MCP connectors in the Connectors Directory, one catalog for claude.ai, Claude Desktop, mobile, Claude Code, and Cowork

The Connectors Directory is a catalog of [MCP](/docs/connectors/building/mcp) servers that work across all Claude products: claude.ai, Claude Desktop, Claude Mobile, Claude Code, and Cowork.

The directory contains both verified connectors and community connectors. Verification isn't a security audit. [Connector verification](/docs/connectors/verification) explains what each label means.

> [!NOTE]
>
> All connectors in the directory are subject to the [Anthropic Software Directory Policy](https://support.claude.com/en/articles/13145358-anthropic-software-directory-policy) and the [Anthropic Software Directory Terms](https://support.claude.com/en/articles/13145338-anthropic-software-directory-terms).

## Understand how the directory works

* The same catalog serves claude.ai, Cowork, Desktop, mobile, and Claude Code
* Directory connectors are eligible for **Suggested Connectors**, the in-chat recommendations Claude shows when a connector is relevant to the user's task. Every directory entry is included automatically
* Ranking is usage-based, similar to other app stores
* Listing a connector doesn't require domain-ownership proof (DNS or `.well-known`). That requirement applies only to the open MCP Registry, not the Connectors Directory
* Partners can't customize the help-docs link shown in the in-product connector setup flow

Directory connectors and custom connectors run on the same infrastructure. See [directory vs custom](/docs/connectors/building/directory-vs-custom).

## Browse the directory

Access the Connectors Directory through:

* **[claude.ai/customize/connectors](https://claude.ai/customize/connectors)** for your own account
* **[Organization settings > Connectors](https://claude.ai/admin-settings/connectors)** for Team and Enterprise Owners

On Team and Enterprise plans, an Owner adds a connector for the organization, and members then connect with their own account. On Enterprise plans, a member whose custom role includes managing the organization's libraries can add one too.
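The rule for who can add a connector for an organization can be written as a small check. This is a minimal sketch, not a Claude API: the `Member` type, its fields, the plan strings, and `can_add_for_org` are hypothetical names chosen for illustration.

```python
from dataclasses import dataclass


# Hypothetical model for illustration; not a Claude API.
@dataclass(frozen=True)
class Member:
    plan: str  # "team" or "enterprise" (illustrative strings)
    is_owner: bool = False
    # True if the member's custom role includes managing the organization's libraries.
    manages_libraries: bool = False


def can_add_for_org(member: Member) -> bool:
    """Return True if the member can add a connector for the whole organization."""
    if member.plan not in ("team", "enterprise"):
        raise ValueError("the rule only covers Team and Enterprise plans")
    if member.is_owner:
        return True
    # The custom-role exception applies on Enterprise only.
    return member.plan == "enterprise" and member.manages_libraries


print(can_add_for_org(Member("enterprise", manages_libraries=True)))  # True
print(can_add_for_org(Member("team", manages_libraries=True)))  # False
```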

## Request a connector on a Team plan

On Team plans, members without permission to enable connectors see a **Request** button on each directory connector instead of a connect action. Selecting **Request** sends the request to your organization's Owners, and the button changes to **Requested** while the request is pending.

If you are an Owner on a Team plan, member requests appear in two places:

* **[Organization settings > Connectors](https://claude.ai/admin-settings/connectors)** shows a **Requested by your team** section above the connector list
* The **Requests** tab under [**Notifications**](https://claude.ai/admin-settings/notifications?tab=requests) in **Organization settings** lists each requested connector

From either location you can enable the connector for your organization or dismiss the request. Claude shows the requesting member the outcome the next time they open the connectors directory.
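The request flow can be pictured as a small state machine. This sketch assumes four states and three actions; the state names, action strings, and `apply_action` helper are hypothetical, and only the **Request** and **Requested** button labels come from the product.

```python
from enum import Enum


# Hypothetical states for illustration; not a Claude API.
class RequestState(Enum):
    NOT_REQUESTED = "not_requested"
    PENDING = "pending"
    ENABLED = "enabled"
    DISMISSED = "dismissed"


# (current state, action) -> next state
TRANSITIONS = {
    (RequestState.NOT_REQUESTED, "request"): RequestState.PENDING,  # member action
    (RequestState.PENDING, "enable"): RequestState.ENABLED,  # Owner action
    (RequestState.PENDING, "dismiss"): RequestState.DISMISSED,  # Owner action
}

# Button text the member sees before an Owner responds.
BUTTON_LABEL = {
    RequestState.NOT_REQUESTED: "Request",
    RequestState.PENDING: "Requested",
}


def apply_action(state: RequestState, action: str) -> RequestState:
    """Return the next state, or raise ValueError if no transition is modeled."""
    try:
        return TRANSITIONS[(state, action)]
    except KeyError:
        raise ValueError(f"cannot {action} from {state.value}") from None


state = apply_action(RequestState.NOT_REQUESTED, "request")
print(BUTTON_LABEL[state])  # Requested
print(apply_action(state, "enable").value)  # enabled
```

The sketch stops at enabled and dismissed. Claude shows the requesting member the outcome the next time they open the connectors directory.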

## How Claude suggests connectors

Claude can suggest a connector when your request needs an app or service, whether or not you've connected it. In chat on [Team and Enterprise plans](https://claude.com/pricing), Claude suggests connectors from the ones your organization has added. To get one your organization hasn't added, see [Request a connector on a Team plan](#request-a-connector-on-a-team-plan).

You don't need to name the connector unless it's for shopping. For example, if you ask Claude to find a trail to hike this weekend, it can suggest a connector for a trail-finding app.
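These rules can be read as a filter over candidate connectors. The following is a rough sketch rather than Claude's actual selection logic: the connector names, categories, and `suggestion_candidates` function are hypothetical. It covers chat on Team and Enterprise plans, and a shopping connector is a candidate only when you name it.

```python
from typing import Optional

# Hypothetical directory: connector name -> kind of need it serves.
DIRECTORY = {"trail-app": "trails", "shop-app": "shopping", "tune-app": "music"}


def suggestion_candidates(
    need: str, org_added: set[str], named: Optional[str] = None
) -> list[str]:
    """Return connectors that could be suggested; connection status is not a factor."""
    pool = set(DIRECTORY) & org_added  # only connectors the organization has added
    matches = {name for name in pool if DIRECTORY[name] == need}
    if need == "shopping":
        # Keep a shopping connector only if the user named it.
        matches &= {named}
    return sorted(matches)


print(suggestion_candidates("trails", {"trail-app"}))  # ['trail-app']
print(suggestion_candidates("trails", {"tune-app"}))  # []
```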

Claude doesn't take payment to recommend any connected app. There are no sponsored rankings, no paid placements, and no advertising.

### When Claude asks you to choose a connector

Claude can ask you to choose before it uses some connectors, such as those for music, restaurant booking, and rides. When it asks, you see the connectors that fit your request, and Claude waits for your choice even if you've already connected one of them. Claude can skip that step when you name the connector, have used it for that kind of request before, or have told Claude to use it.

Claude can use other connectors you've connected without asking you to choose.
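The conditions in this section can be summarized as a single predicate. This is a simplified sketch with hypothetical names (`CHOICE_CATEGORIES`, `expect_choice_prompt`, and its parameters). It lists only the example categories named above and treats "can ask" and "can skip" as if they always happen, which the product doesn't promise.

```python
# Only the example categories named on this page; the real set may be larger.
CHOICE_CATEGORIES = {"music", "restaurant booking", "rides"}


def expect_choice_prompt(
    category: str,
    named: bool = False,
    used_before: bool = False,
    told_to_use: bool = False,
) -> bool:
    """Hypothetical helper: True if you should expect Claude to ask you to choose."""
    if category not in CHOICE_CATEGORIES:
        return False
    # Any one of these signals lets Claude skip the question.
    return not (named or used_before or told_to_use)


print(expect_choice_prompt("music"))  # True
print(expect_choice_prompt("music", named=True))  # False
```

There is no parameter for whether a connector is already connected, because an existing connection alone doesn't skip the question.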

### Turn off connector suggestions

To stop Claude from searching the directory for connectors to suggest, go to [**Settings > Capabilities**](https://claude.ai/settings/capabilities) on claude.ai or in the Claude desktop app, and turn off the **Connector search** toggle. The toggle is on by default.

Your connectors stay connected when you turn it off. In new chats, Claude also stops [asking you to choose a connector](#when-claude-asks-you-to-choose-a-connector). To get suggestions in new chats, turn the **Connector search** toggle back on.
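One way to model the toggle is by its effect on new chats. This is a minimal sketch; `Account`, `NewChat`, their fields, and the connector name are hypothetical, and it says nothing about chats already in progress.

```python
from dataclasses import dataclass, field


# Hypothetical types for illustration; not a Claude API.
@dataclass(frozen=True)
class NewChat:
    suggests_connectors: bool
    asks_to_choose: bool
    connected: frozenset


@dataclass
class Account:
    connected: set = field(default_factory=set)
    connector_search: bool = True  # the toggle is on by default

    def start_chat(self) -> NewChat:
        # The toggle gates both behaviors and leaves connections untouched.
        return NewChat(
            suggests_connectors=self.connector_search,
            asks_to_choose=self.connector_search,
            connected=frozenset(self.connected),
        )


account = Account(connected={"trail-app"})
account.connector_search = False
chat = account.start_chat()
print(chat.suggests_connectors, "trail-app" in chat.connected)  # False True
```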

To stop Claude from using a connector in a conversation, see [Use the connector in a conversation](/docs/connectors/getting-started#use-the-connector-in-a-conversation). To sign Claude out of the service or set which tools need your approval, see [Manage or disconnect a connector](/docs/connectors/getting-started#manage-or-disconnect-a-connector).

## Recognize when a connector's endpoint changes

Occasionally a provider updates the endpoint URL behind its directory listing, for example moving a server from `https://mcp.example.com/sse` to `https://mcp.example.com/mcp`. This is a routine change on the provider's side. Here is what you may notice in Claude:

* **Your existing connection keeps working.** Connectors you added before the change continue to use the endpoint they were installed with, and your authentication is unaffected
* **Your connection appears as a custom connector.** Because its endpoint no longer matches the updated directory listing, it's labeled as custom instead of showing as a named directory connector
* **The directory listing shows as not installed.** Adding the connector from the directory again without removing the original gives you two connections: your original one and a new one on the updated endpoint

To move to the new endpoint, remove the connector and re-add it from the directory. Claude prompts you to authenticate with the service again.

## Submit to the directory

Organizations can submit their MCP servers for review and inclusion in the directory:

**1. Review the submission guidelines**

Review the [submission guidelines](/docs/connectors/building/submission).

**2. Meet the standards**

Make sure your server meets the directory's security and compatibility standards.

**3. Submit in the developer portal**

Submit through the developer portal at [claude.ai/directory/manage](https://claude.ai/directory/manage).

Anyone on a paid Claude plan can submit, except that on Team and Enterprise plans an Owner submits. See [who can submit to the directory](/docs/directory/publish#confirm-you-can-submit-to-the-directory) for the role and organization requirements. After publication, the developer portal also shows your server's health and usage; see [Manage your directory listing](/docs/connectors/building/managing-your-listing).
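The submission rule can be sketched as a quick pre-check. The `passes_plan_check` function and its parameters are hypothetical, and it covers only the plan and role conditions stated here, so the linked requirements page remains the reference.

```python
def passes_plan_check(paid: bool, org_plan: bool, is_owner: bool = False) -> bool:
    """Hypothetical pre-check; org_plan means a Team or Enterprise plan."""
    if not paid:
        return False  # submitting requires a paid plan
    if org_plan:
        return is_owner  # on Team and Enterprise, an Owner submits
    return True


print(passes_plan_check(paid=True, org_plan=False))  # True
print(passes_plan_check(paid=True, org_plan=True))  # False
```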

## Next steps

* [Connector verification](/docs/connectors/verification): what the Verified and Community labels mean
* [Get started with connectors](/docs/connectors/getting-started): set up a connector and use it in conversations
* [Build an MCP server for Claude](/docs/connectors/building/index): create your own MCP server