# Get started with connectors
Source: https://claude.com/docs/connectors/getting-started

Connect Claude to an app or service from the Connectors directory, turn the connector on in a conversation, and manage or disconnect it later.

A connector links Claude to an outside app or service, such as your calendar, your documents, or your issue tracker, so Claude can find information there and take actions for you.

This page is for anyone who wants to add a connector to their own Claude account, in claude.ai or the Claude desktop app. You connect one from Anthropic's directory, use it in a conversation, and learn where to turn it off or disconnect it afterward.

If you already know which connector you want, open the [Connectors directory](https://claude.ai/customize/connectors) and follow [Add a connector from the directory](#add-a-connector-from-the-directory).

> [!NOTE]
>
> * If the service you want isn't in the directory and you have its server URL, see [Add a connector that isn't in the directory](/docs/connectors/custom/add-unlisted#add-a-connector-by-url)
> * If you're building a connector, see [Build an MCP server for Claude](/docs/connectors/building/index)
> * If you're a Team or Enterprise Owner deciding which connectors your organization offers, see [Browse the directory](/docs/connectors/directory#browse-the-directory) to add them from organization settings and handle member requests

## Before you begin

To add a connector you need:

* A Claude account, signed in at claude.ai or in the Claude desktop app
* An account with the service you're connecting. That service is run by its provider, which may require its own account or paid plan. Some connectors let you sign up with your Claude account while you connect

On Team and Enterprise plans, an Owner adds a connector for the organization, and members then connect with their own account.

## Add a connector from the directory

The Connectors directory lists the connectors that Anthropic and other providers offer.

**1. Open the Connectors directory**

Go to the [Connectors directory](https://claude.ai/customize/connectors). In the desktop app, select **Customize** in the sidebar, then **Connectors**. If the sidebar shows **Plugins** instead, select **Plugins**.

**2. Find the connector**

If you see **Discover**, select it. Enter a service name in the search box, or look through the categories, then select a connector to open its page.

Each listing carries a Verified or Community label. [Connector verification](/docs/connectors/verification) explains what each one means.

**3. Start the connection**

Select **Connect to Claude** or **Add**, whichever the page shows. Some connectors first ask for details such as a server URL or the region your account is hosted in. Enter them and continue.

On a Team or Enterprise plan, what you see depends on whether the connector has been added for your organization and whether you're an Owner:

* If it has been added, connect with your own account
* If it hasn't and you aren't an Owner, you see **Request**, or a note to ask an organization Owner, instead of a connect button. [Request a connector on a Team plan](/docs/connectors/directory#request-a-connector-on-a-team-plan) covers what happens next
* If it hasn't and you're an Owner, select **Connect for your team** or **Make available to org members** to add the connector for everyone in your organization. If the connector's page has an **Admin** menu, the option is in that menu. Then connect your own account with **Connect to Claude** or **Add**, whichever the page shows
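
These Team and Enterprise cases can be summarized as a small decision function. This is a minimal sketch for illustration, not Claude's code: the function `next_steps` and its parameters are hypothetical, and it assumes the **Request** case applies only to people who aren't Owners.

```python
def next_steps(added_for_org: bool, is_owner: bool) -> list[str]:
    """Hypothetical helper: list the steps to take on a connector's page."""
    connect = "Connect to Claude / Add"
    if added_for_org:
        # Already added for the organization: connect your own account.
        return [connect]
    if is_owner:
        # An Owner adds the connector for everyone, then connects their own account.
        return ["Connect for your team / Make available to org members", connect]
    # Assumption: only non-Owners see the request path.
    return ["Request / ask an Owner"]


print(next_steps(added_for_org=False, is_owner=False))  # ['Request / ask an Owner']
```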

**4. Sign in to the service**

If Claude asks **How do you want to sign in?**, select **Continue with Claude** to sign up or sign back in with your Claude account. For any other login, select **Use a different login**.

Claude takes you to the service's sign-in page:

* On claude.ai, the page opens in the same browser tab
* In the desktop app, the page opens in your browser

Sign in, review the access Claude asks for, and approve it.

A connector that doesn't use sign-in connects as soon as you select the button, with no page to visit.

**5. Confirm the connection**

When sign-in finishes and you're back in Claude, the connector is in the list of [your connectors](https://claude.ai/customize/connectors/yours), with no **Connect** button.

## Use the connector in a conversation

A connected connector is available in your conversations on the web, desktop, and mobile. You choose in each conversation whether Claude can use it.

**1. Make sure the connector is on**

In a new or existing chat, select **+** in the message box and find the connector under **Connectors** or **Plugins**. The toggle next to it controls whether Claude can use the connector in this conversation. If it's off, turn it on.

**2. Ask for something the service holds**

Send a message that needs the service, such as "What's on my calendar tomorrow afternoon?" for a calendar connector or "Summarize the open issues assigned to me" for an issue tracker.

**3. Approve the tool call**

Claude can ask for your approval before it uses one of the connector's tools. Select **Allow once** to continue, or **Always allow** to skip the prompt for that tool from now on. You can change this later under the connector's [tool permissions](#manage-or-disconnect-a-connector).

To stop Claude from using a connector in a conversation, select **+** in the message box and turn off the connector's toggle. Outside a project, this also turns the connector off in your new chats until you turn it back on.

Turning the toggle off doesn't disconnect the connector: Claude is still signed in to the service on your account. To sign Claude out of the service entirely, [disconnect the connector](#manage-or-disconnect-a-connector).
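
The toggle and the connection are two separate pieces of state, which a short model can make concrete. This is a rough sketch, not how Claude stores these settings: the classes and field names are hypothetical, and it covers only chats outside a project.

```python
from dataclasses import dataclass, field


@dataclass
class ConnectorState:
    """Hypothetical account-level state for one connector."""
    connected: bool = True        # Claude is signed in to the service
    on_in_new_chats: bool = True  # starting toggle position for new chats


@dataclass
class Chat:
    """Hypothetical per-conversation state, for a chat outside a project."""
    connector: ConnectorState
    toggle_on: bool = field(init=False)

    def __post_init__(self) -> None:
        self.toggle_on = self.connector.on_in_new_chats

    def set_toggle(self, on: bool) -> None:
        self.toggle_on = on
        # Outside a project, the choice carries over to new chats.
        self.connector.on_in_new_chats = on

    def can_use(self) -> bool:
        # Claude needs both a live connection and the toggle turned on.
        return self.connector.connected and self.toggle_on


calendar = ConnectorState()
Chat(calendar).set_toggle(False)
print(Chat(calendar).can_use(), calendar.connected)  # False True
```

In this model, `set_toggle` never changes `connected`, which is why the new chat can't use the connector even though Claude is still signed in.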

## Choose when Claude loads connector tools

A connector gives Claude tools, which are the actions Claude can take in the service, such as searching your calendar. The more connectors you turn on, the more room in the chat their tools can take up.

To set when Claude loads those tools, go to [**Settings > Capabilities**](https://claude.ai/settings/capabilities) on claude.ai or in the Claude desktop app, and select an option from the **Connectors in new chats** menu. You can keep the default, or choose the option that fits how you use your connectors:

* **Only when a chat needs them**: Claude searches for a tool when your request calls for it. This leaves more room in the chat for your messages and files, but Claude may take an extra step first
* **At the start of every chat**: In some chats, Claude can use a tool without searching for it first. In other chats, Claude still searches for a connector's tools. Loaded tools leave less room in the chat for your messages and files
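
The room that loaded tools take up comes down to simple arithmetic. The sketch below is illustrative only: the tool names, sizes, and capacity are made-up values in arbitrary units.

```python
def room_left(capacity: int, tool_sizes: dict[str, int],
              loaded: set[str]) -> int:
    """Hypothetical helper: room left for messages and files after tools load."""
    return capacity - sum(tool_sizes[name] for name in loaded)


# Hypothetical tool names and sizes, in arbitrary units.
tools = {"search_calendar": 4, "create_event": 6, "list_issues": 5}

print(room_left(100, tools, {"search_calendar"}))  # 96
print(room_left(100, tools, set(tools)))           # 85
```

The gap between the two results grows with each extra tool that's loaded.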

To change the option in a chat you've already started, select **+** in the message box, find **Tool access** under **Connectors** or under **Plugins > Connectors**, and select an option. There, **Only when a chat needs them** is named **Load tools when needed**, and **At the start of every chat** is named **Tools already loaded**.

The option you select under **Tool access** applies to that chat. Outside a project, it also becomes your **Connectors in new chats** setting. In a project, it can also change that setting.
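
Because the same two options have different names in each place, a small lookup can help keep them straight. This is a minimal sketch with hypothetical names (`CHAT_TO_SETTINGS`, `possible_settings`). It assumes that in a project the setting may or may not change, so it returns every value the setting could hold afterward.

```python
# Tool access label in a chat -> matching Connectors in new chats label.
CHAT_TO_SETTINGS = {
    "Load tools when needed": "Only when a chat needs them",
    "Tools already loaded": "At the start of every chat",
}


def possible_settings(selected: str, current: str, in_project: bool) -> set[str]:
    """Hypothetical helper: values Connectors in new chats could hold afterward."""
    updated = CHAT_TO_SETTINGS[selected]
    if in_project:
        # Assumption: in a project, the setting either changes or stays as it was.
        return {updated, current}
    # Outside a project, the selection becomes the setting.
    return {updated}


print(possible_settings("Tools already loaded", "Only when a chat needs them", False))
# {'At the start of every chat'}
```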

## Manage or disconnect a connector

Each connector you've added has its own page. Go to [your connectors](https://claude.ai/customize/connectors/yours) and select the connector. From that page you can:

* **Set tool permissions**: under **Tool permissions**, choose **Always allow**, **Needs approval**, **Always ask**, or **Blocked** for each group of tools or for a single tool. To have Claude ask even in **Auto** mode, select [**Always ask**](/docs/cowork/safety#have-claude-always-ask-before-using-a-connector-tool), which isn't available on every account
* **Disconnect**: select **Disconnect**, on the page or in its three-dot menu, to sign Claude out of the service. The connector's page then shows **Connect**, so you can sign in again later
* **Remove**: open the three-dot menu and select **Remove** to take the connector off your account. On Team and Enterprise plans, an Owner removes a connector for the organization from **Organization settings > Connectors**
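
One way to read the four tool permissions is as a lookup followed by a decision. This sketch is an interpretation, not Claude's logic: the function and tool names are hypothetical.

```python
def decide(tool: str, tool_perms: dict[str, str], auto_mode: bool,
           destructive: bool = False) -> str:
    """Hypothetical helper: what happens when Claude wants to use a tool."""
    permission = tool_perms[tool]
    if permission == "Blocked":
        return "block"
    if permission == "Always allow":
        # In Auto mode, a tool its connector marks as destructive is still checked, or Claude asks first.
        return "check or ask" if auto_mode and destructive else "run"
    if permission == "Always ask":
        return "ask"  # asks even in Auto mode
    # Remaining case is Needs approval.
    # In Auto mode, Claude can skip this prompt unless an automated check flags the action as risky.
    return "may skip prompt" if auto_mode else "ask"


# Hypothetical tool names.
permissions = {"create_event": "Needs approval", "delete_event": "Always ask"}

print(decide("create_event", permissions, auto_mode=True))  # may skip prompt
print(decide("delete_event", permissions, auto_mode=True))  # ask
```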

If Claude loses access to the service later, the connector's row shows **Reconnect**. Select it and sign in again.
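
Disconnecting, removing, and reconnecting can be pictured as moves between a few states. The transition table below is a minimal sketch: the state names and the `lose access` event are hypothetical labels, and it assumes sign-in succeeds.

```python
# (current state, action) -> next state. State names are hypothetical labels.
TRANSITIONS = {
    ("connected", "Disconnect"): "disconnected",
    ("disconnected", "Connect"): "connected",        # assumes sign-in succeeds
    ("connected", "lose access"): "needs reconnect",
    ("needs reconnect", "Reconnect"): "connected",   # assumes sign-in succeeds
    ("connected", "Remove"): "removed",
}


def run(state: str, actions: list[str]) -> str:
    """Apply each action in order; raises KeyError for a pair not in the table."""
    for action in actions:
        state = TRANSITIONS[(state, action)]
    return state


print(run("connected", ["Disconnect", "Connect"]))  # connected
print(run("connected", ["lose access", "Reconnect", "Remove"]))  # removed
```

In this table, a disconnected connector has a direct path back through **Connect**, while a removed one has none because it's no longer on your account.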

## Where connectors work

Connectors work across the Claude apps, but the kinds of connector supported vary by app:

* **claude.ai on the web**: remote connectors, including MCP Apps that display interactive content in the conversation
* **Claude desktop app**: remote connectors, plus local connectors installed as desktop extensions
* **Claude mobile app**: remote connectors
* **Claude Code**: the connectors you add in claude.ai are available in Claude Code, in the terminal and in cloud sessions, when you sign in with your Claude account. See [Use MCP servers from claude.ai](https://code.claude.com/docs/en/mcp#use-mcp-servers-from-claude-ai)
* **Cowork**: connectors and plugins

Most connectors are remote services that you sign in to, as the steps on this page describe. A local connector is a desktop extension, packaged as an MCP Bundle (MCPB), that runs on your computer in the Claude desktop app. To add one, see [Install a local connector in the desktop app](/docs/connectors/custom/add-unlisted#install-a-local-connector-in-the-desktop-app).
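
The remote and local distinction decides where a connector can run, which can be written as a small lookup. This sketch uses hypothetical names (`SUPPORTED_KINDS`, `apps_for`) and covers only the web, desktop, and mobile apps, whose entries name the kinds explicitly.

```python
# Hypothetical table; Claude Code and Cowork are left out on purpose.
SUPPORTED_KINDS = {
    "web": {"remote"},
    "desktop": {"remote", "local"},  # local means a desktop extension (MCPB)
    "mobile": {"remote"},
}


def apps_for(kind: str) -> list[str]:
    """Return the apps in the table that support the given connector kind."""
    return [app for app, kinds in SUPPORTED_KINDS.items() if kind in kinds]


print(apps_for("remote"))  # ['web', 'desktop', 'mobile']
print(apps_for("local"))   # ['desktop']
```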

## Next steps

* [Connectors directory](/docs/connectors/directory): how the directory is organized and how requests work on a Team plan
* [Add a connector that isn't in the directory](/docs/connectors/custom/add-unlisted): connect Claude to any remote MCP server by its URL, or install a desktop extension
* [Install and use plugins](/docs/plugins/overview#bundled-connectors): add a plugin that bundles connectors with the skills that use them
* [Connectors, skills, and plugins](/docs/extend/overview): decide which of the three fits what you want Claude to do