# Use interactive connectors
Source: https://claude.com/docs/connectors/interactive

Work in a connector's own app inside a Claude conversation: find interactive connectors, know what asks for approval, and turn their tools off.

An interactive connector lets you work in a connected service, such as a task tracker or analytics tool, without leaving your conversation with Claude. When you ask for something the connector can show, Claude displays an app from that service in the conversation, and you can click, filter, or edit in it. Some selections you make in the app take effect in the service immediately, so learn [what asks for your approval](#approvals-in-an-interactive-connector) before you start.

For example, ask Claude about a project, and your task tracker's connector displays the project board, where you can check off tasks as you work. To see a different project, ask Claude for it.

You can use interactive connectors in [claude.ai](https://claude.ai) on the web, in the [Claude desktop app](https://claude.com/download), and in Claude for [iOS](https://apps.apple.com/us/app/claude-by-anthropic/id6473753684) and [Android](https://play.google.com/store/apps/details?id=com.anthropic.claude). Each connector's developer builds the app that comes with it, so what you see and what you can do vary from one connector to the next.

> [!NOTE]
>
> These cases are covered on other pages:
>
> * **Adding your first connector**: see [Get started with connectors](/docs/connectors/getting-started)
> * **Building an app for your own connector**: see [Get started with MCP Apps](/docs/connectors/building/mcp-apps/getting-started)
> * **Charts and diagrams that Claude makes itself**: see [Custom visuals in chat and Cowork](https://support.claude.com/en/articles/13979539-custom-visuals-in-chat-and-cowork)

## Find an interactive connector

To see only interactive connectors, look for **In-chat UI** in the Connectors directory:

* **claude.ai and the desktop app**: open the directory's [In-chat UI list](https://claude.ai/directory/in-chat-ui)
* **Claude for iOS and Android**: select **+** in the message box, select **Connectors**, then select **+** at the top of the page to open the directory. If a menu opens, select **Browse connectors**. In the directory, open the sort and filter menu and select **In-chat UI**. A connector's row can also show an **Interactive** label.

To connect one in claude.ai or the desktop app, follow [Add a connector from the directory](/docs/connectors/getting-started#add-a-connector-from-the-directory). The app comes with the connector, so there's nothing else to turn on.

## Use an interactive connector in a conversation

The steps are the same in claude.ai, the desktop app, and Claude for iOS and Android. On iOS and Android, **+** opens a menu where you select **Connectors** to see your connectors.

**1. Make sure the connector is on**

In the message box, select **+** and find the connector under **Connectors** or **Plugins**. If its toggle is off, turn it on.

**2. Ask for something the connector can show**

For example, ask "Show my open tasks" for a task tracker. If more than one of your connectors could answer, name the service you want in your message, or turn the others off in the **+** menu.

**3. Approve the tool if Claude asks**

Select **Allow once**, or **Always allow** so that Claude doesn't ask about that tool next time.

**4. Work in the app**

Depending on the connector, you can filter a list, check off a task, or send a message you drafted.

If the app doesn't appear, check that the connector is on in the **+** menu, then ask again and name the service in your message. For more to try, see [The interface isn't appearing](https://support.claude.com/en/articles/13454812-use-interactive-connectors-in-claude#h_99978507e0) in the Help Center.

To see something else, ask Claude, which can add a new copy of the app to the conversation. The earlier copy stays where it was and can be out of date, so work in the newest one.

If an app has a full-screen button, use it to give a document or a dashboard more room. The message box stays on screen, so you can keep asking Claude while you work.

## Approvals in an interactive connector

An action in the connected service can start with Claude or with the app:

* **Claude uses one of the connector's tools**: [your settings decide when Claude asks](#when-claude-asks-before-using-a-tool)
* **The app uses a tool**: an app can use its own connector's tools without a prompt, such as when you select something in it, within the access you allowed when you connected the connector. The change can happen in the service immediately. Check what a button does before you select it, as you would on the service's own site.
* **The app sends Claude a message**: Claude acts on it only with your agreement. You agree by allowing the message or by sending it yourself from the message box. If you select **Always allow** for an app's messages, Claude can act on later ones without asking. To make Claude ask again, change that setting under the connector's [tool permissions](/docs/connectors/getting-started#manage-or-disconnect-a-connector).
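
The three cases can be sketched as one check for whether an action waits for you. This is a simplified model, not Claude's implementation. The names `Origin`, `waits_for_you`, `claude_would_ask`, and `messages_always_allowed` are hypothetical, and `claude_would_ask` stands in for the result of your tool settings.

```python
from enum import Enum


class Origin(Enum):
    """Hypothetical labels for where an action starts."""
    CLAUDE_USES_TOOL = "Claude uses a tool"
    APP_USES_TOOL = "the app uses a tool"
    APP_SENDS_MESSAGE = "the app sends Claude a message"


def waits_for_you(
    origin: Origin,
    *,
    claude_would_ask: bool = True,
    messages_always_allowed: bool = False,
) -> bool:
    if origin is Origin.CLAUDE_USES_TOOL:
        # Assumption: your tool settings are reduced to one yes/no value.
        return claude_would_ask
    if origin is Origin.APP_USES_TOOL:
        # The app can use its own connector's tools without a prompt.
        return False
    # Messages wait for you unless you selected Always allow for them.
    return not messages_always_allowed


print(waits_for_you(Origin.APP_USES_TOOL))      # False
print(waits_for_you(Origin.APP_SENDS_MESSAGE))  # True
```

The app's own tool use is the one case that never waits in this model, which is why it helps to check a button before you select it.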

### When Claude asks before using a tool

Check these settings to know whether Claude asks you first:

* **The tool's permission**: each tool has a setting, such as **Always allow**, **Needs approval**, or **Blocked**. Claude skips the question for a tool you've set to **Always allow**. A tool starts at **Needs approval**, unless its connector comes with that tool already allowed. To change it, go to the connector's [tool permissions](/docs/connectors/getting-started#manage-or-disconnect-a-connector).
* **Permission mode in the message box**: if your message box has this setting, you choose **Manual** or **Auto**, and your choice applies to the whole conversation. In **Manual**, Claude asks before it uses a **Needs approval** tool. In **Auto**, Claude can use that tool without asking, unless an automated check flags the action as risky. New conversations can open in **Auto**, so check the mode before you start. Find the setting in the message box:
  * **claude.ai and the desktop app**: select the button that shows the current mode, **Manual** or **Auto**, to open the **Permission mode** menu
  * **Claude for iOS and Android**: select **+**. The **Permission** row shows the current mode. Select the row, then select **Manually approve** for **Manual** or **Automatically approve** for **Auto**.
* **Your organization's setting**: on [Team and Enterprise plans](https://claude.com/pricing), Claude may still ask before using a tool that can make changes, even at **Always allow** or in **Auto**, unless an admin allows Claude to skip the question.

To approve each use of a tool yourself, leave the tool at **Needs approval** and select **Manual**. For more on **Manual** and **Auto**, see [Choose how much Claude checks with you](https://support.claude.com/en/articles/16761823-claude-cowork-and-chat-are-one-claude#h_31a2a65ab3) in the Help Center.
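
One way to see how these settings combine is as a short decision function. This is a minimal sketch, and the order of the checks is an assumption rather than Claude's documented logic. The names `decide`, `flagged_risky`, and `org_still_asks` and the return values are hypothetical.

```python
def decide(
    permission: str,
    mode: str,
    *,
    flagged_risky: bool = False,
    org_still_asks: bool = False,
) -> str:
    """Hypothetical model: return "blocked", "ask", or "run" for one tool use."""
    # Assumption: the checks run in this order.
    if permission == "Blocked":
        return "blocked"
    if org_still_asks:
        # Assumption: stands in for an organization that still asks
        # before a tool that can make changes.
        return "ask"
    if permission == "Always allow":
        return "run"
    # The tool is at Needs approval, so the mode and the risk check decide.
    if mode == "Manual" or flagged_risky:
        return "ask"
    return "run"


print(decide("Needs approval", "Manual"))                     # ask
print(decide("Needs approval", "Auto"))                       # run
print(decide("Always allow", "Auto", org_still_asks=True))    # ask
```

In this model, the permission mode matters only for a tool at **Needs approval**.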

## Turn interactive tools off

If you don't want a connector's app in your conversations, block the tool that opens it. Claude then can't use that tool at all, so a request that used to bring up the app, such as "Show my open tasks", may get no answer. The connector's other tools keep working.
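
As a rough sketch, blocking works like removing one tool from the set Claude can use. The tool names and the `usable_tools` function are hypothetical, and `show_task_board` is assumed to be the tool that opens the app.

```python
def usable_tools(permissions: dict[str, str]) -> list[str]:
    """Hypothetical helper: list every tool that isn't set to Blocked."""
    return sorted(name for name, setting in permissions.items() if setting != "Blocked")


# Hypothetical tool names for a task tracker's connector.
permissions = {
    "show_task_board": "Blocked",  # Assumption: this tool opens the app.
    "list_projects": "Always allow",
    "update_task": "Needs approval",
}

print(usable_tools(permissions))  # ['list_projects', 'update_task']
```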

### Block interactive tools for yourself

In claude.ai on the web and in the desktop app, follow these steps:

**1. Open the connector**

Go to [your connectors](https://claude.ai/customize/connectors/yours) and select the connector.

**2. Find the interactive tools**

Under **Tool permissions**, find **Interactive tools**.

**3. Block the tools**

Select **Blocked** for the whole group or for a single tool.

In Claude for iOS and Android, select **+** in the message box, select **Connectors**, and select the connector to see its tools. Each tool has the same **Blocked** choice. The mobile apps list the tools without an **Interactive tools** group, so note the tools' names on the web first.

To unblock a tool, select **Needs approval** or **Always allow** in the same place.

### Block interactive tools for your organization

On [Team and Enterprise plans](https://claude.com/pricing), an Owner can block a tool for everyone in the organization. First, note which tools to block: open the connector in [your connectors](https://claude.ai/customize/connectors/yours) and look under **Interactive tools**. Then follow these steps:

**1. Open the connector in organization settings**

Go to [**Organization settings > Connectors**](https://claude.ai/admin-settings/connectors) and select the connector.

**2. Find the tool permissions**

Find **Tool permission restrictions** or **Tool permissions**. If you see tabs, look under **Tools** or **Configuration**. If no tools are listed, connect the connector with your own account first.

**3. Restrict each interactive tool**

Select **Blocked** for each interactive tool.

The restriction applies to everyone in your organization who uses the connector, and individual users can't override it. For what else an Owner can restrict, see [Restrict actions within connected services](https://support.claude.com/en/articles/11176164-use-connectors-to-extend-claude-s-capabilities#h_9fa8289074) in the Help Center.
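
The following minimal sketch shows how an organization's block can take precedence over a user's own setting. It covers only the **Blocked** restriction. The `effective_permission` function, its parameters, and the tool names are hypothetical.

```python
def effective_permission(
    tool: str,
    user_settings: dict[str, str],
    org_blocked: set[str],
) -> str:
    """Hypothetical model of the setting that applies to one user."""
    if tool in org_blocked:
        # The Owner's block wins over whatever the user selected.
        return "Blocked"
    # Assumption: a tool the user never changed is at Needs approval
    # (this ignores connectors that come with a tool already allowed).
    return user_settings.get(tool, "Needs approval")


# Hypothetical tool names.
user_settings = {"show_task_board": "Always allow", "list_projects": "Always allow"}
org_blocked = {"show_task_board"}

print(effective_permission("show_task_board", user_settings, org_blocked))  # Blocked
print(effective_permission("list_projects", user_settings, org_blocked))    # Always allow
```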

## How much to trust an app

The connector's developer provides the app and is responsible for the content it shows, so trust an app only as far as you trust that developer. To see how closely Anthropic has reviewed a connector, check its label against [Connector verification](/docs/connectors/verification). Claude can also mark a connector **Unverified** while its app is open. That mark goes with the [Custom](/docs/connectors/verification#custom) label: the connector was added by its address, not from the directory, and Anthropic hasn't reviewed it.

Claude also limits what any app can do:

* **Where the app runs**: in a sandboxed frame
* **What the app can contact**: a connector has to declare in advance which external domains its app needs
* **What the app can do in the service**: only what you allowed when you connected the connector
* **Camera and microphone**: on iOS, an app can use them only after you allow it. On Android, an app can't use them.
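
The camera and microphone limit can be sketched as a check. The function name is hypothetical.

```python
def can_use_camera_or_mic(platform: str, user_allowed: bool) -> bool:
    """Hypothetical check that covers only iOS and Android."""
    if platform == "ios":
        return user_allowed  # Only after you allow it.
    if platform == "android":
        return False  # Not available, whatever you allow.
    raise ValueError(f"not covered by this sketch: {platform}")


print(can_use_camera_or_mic("android", True))  # False
```

This check limits what an app can reach, not whether its content is accurate, so your trust in the developer still matters.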

## Next steps

* [Get started with connectors](/docs/connectors/getting-started): add, turn off, or disconnect a connector
* [Connector verification](/docs/connectors/verification): what the Verified, Community, and Custom labels mean
* [Connectors directory](/docs/connectors/directory): how the directory is organized