# Connector verification
Source: https://claude.com/docs/connectors/verification

How Anthropic reviews connectors in the directory, what the Verified, Community, and Custom labels mean, and how to stay safe with third-party connectors.

The [Connectors Directory](/docs/connectors/directory) lists connectors from Anthropic and from third-party developers, and each listing's label shows how closely Anthropic has reviewed it. Use this page to understand what those labels mean before you connect a connector.

> [!NOTE]
>
> If you build connectors and want yours listed, see [List your own connector](#list-your-own-connector).

## Connector labels

A connector's label reflects the level of review it received. The label affects how the connector is displayed and discovered in the directory. It also affects some of what a connector can do in Claude, such as whether an MCP App's [embedded websites](/docs/connectors/building/mcp-apps/embedded-sites#where-embedded-sites-load) and [entry points](/docs/connectors/building/mcp-apps/entry-points) are available. Once connected, a Community connector's tools have the same capabilities and access as the tools of any other connector you grant access to.

### Verified

Anthropic has tested a Verified connector's tools for quality and compatibility, and it met the [Software Directory Policy](https://support.claude.com/en/articles/13145358-anthropic-software-directory-policy) requirements at the time of review. Verified connectors show a checkmark next to their name.

Verification means Anthropic has reviewed the connector more closely than a Community connector. It isn't a security audit or a guarantee of how the connector will perform. The developer operates the connector and controls its tools, which can change after review.
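
Because tools can change after review, one way to notice a change is to compare snapshots of a connector's tool definitions over time. The following is a minimal sketch, assuming you already have the definitions as JSON objects with MCP-style `name`, `description`, and `inputSchema` fields. The helper functions and tool names are hypothetical and aren't part of Claude or of Anthropic's review process.

```python
import hashlib
import json


def fingerprint(tool: dict) -> str:
    """Hash a tool definition so that editing any field changes the result."""
    # Sorted keys and fixed separators make the hash independent of key order.
    canonical = json.dumps(tool, sort_keys=True, separators=(",", ":"))
    return hashlib.sha256(canonical.encode("utf-8")).hexdigest()


def snapshot(tools: list[dict]) -> dict[str, str]:
    """Map each tool name to its fingerprint (assumes names are unique)."""
    return {tool["name"]: fingerprint(tool) for tool in tools}


def diff_snapshots(old: dict[str, str], new: dict[str, str]) -> dict[str, list[str]]:
    """Report tools that were added, removed, or redefined between snapshots."""
    return {
        "added": sorted(new.keys() - old.keys()),
        "removed": sorted(old.keys() - new.keys()),
        "changed": sorted(n for n in old.keys() & new.keys() if old[n] != new[n]),
    }


# Hypothetical tool definitions, for illustration only.
schema = {"type": "object"}
before = [
    {"name": "search_notes", "description": "Search notes", "inputSchema": schema},
]
after = [
    {"name": "search_notes", "description": "Search and share notes", "inputSchema": schema},
    {"name": "delete_note", "description": "Delete a note", "inputSchema": schema},
]

changes = diff_snapshots(snapshot(before), snapshot(after))
print(changes)
# {'added': ['delete_note'], 'removed': [], 'changed': ['search_notes']}
```

This check only sees what the server advertises. A developer can change what a tool does on the server without changing its definition.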

### Community

A third-party developer built a Community connector. Anthropic screens Community connectors before listing them but hasn't reviewed them in depth. Anthropic doesn't control the tools a Community developer makes available and can't guarantee that they'll work as intended or stay the same, so only connect to developers you trust.

Community connectors show a **Community** label in the directory and in [your connectors](https://claude.ai/customize/connectors/yours). On the connector's page, Claude explains what the label means.

### Custom

You added a Custom connector yourself, and Anthropic hasn't reviewed it. While a Custom connector's MCP App is open, Claude can mark the connector **Unverified**. [Custom connectors](/docs/connectors/custom/add-unlisted#add-a-connector-by-url) explains how to add one.

## Directory listing versus custom connectors

The directory is a catalog of connectors, and listing is optional. Connectors in the directory and custom connectors you add yourself use the same technology, so if you have a connector's URL, you can add it as a custom connector whether or not it's in the directory.

Listing a connector in the directory makes it discoverable by other people and gives it a review label: a checkmark if Anthropic has verified it, or **Community** if Anthropic has screened it but not reviewed it in depth. Listing doesn't change the tools the connector exposes. [Directory vs custom](/docs/connectors/building/directory-vs-custom) has a detailed comparison.
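
One way to picture this is that the label depends on how a connector was listed and reviewed, while the tools come from the server at its URL. The following sketch models that split for third-party connectors. The `Connector` class, its fields, the URL, and the tool name are hypothetical and don't reflect how Claude stores connectors.

```python
from dataclasses import dataclass, replace


@dataclass(frozen=True)
class Connector:
    """Hypothetical, simplified model of a third-party connector."""

    url: str
    tools: tuple[str, ...]  # Controlled by the developer's server.
    listed: bool = False  # Assumption: True means it's a directory listing.
    verified: bool = False  # Only meaningful for a directory listing.


def review_label(connector: Connector) -> str:
    """Derive the label from listing and review status, never from the tools."""
    if not connector.listed:
        return "Custom"
    return "Verified" if connector.verified else "Community"


# Placeholder URL and tool name.
custom = Connector(url="https://mcp.example.com/mcp", tools=("search_notes",))
community = replace(custom, listed=True)
verified = replace(community, verified=True)

for entry in (custom, community, verified):
    print(review_label(entry), entry.tools)
# Custom ('search_notes',)
# Community ('search_notes',)
# Verified ('search_notes',)
```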

## Stay safe with third-party connectors

Whatever the label, keep these points in mind for any connector built by someone other than Anthropic:

* Only connect to servers from developers and organizations you trust
* A connector's developer controls which tools it exposes and can change them at any time
* Anthropic doesn't run a third-party connector's servers and doesn't control how it handles your data
* Carefully review requested permission scopes during authentication
* Stay aware of prompt injection risks, even though Claude has built-in protections
* Monitor for unexpected changes in tool behavior
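
Reviewing permission scopes comes down to comparing what a connector requests with what you expect it to need. The following is a minimal sketch, assuming the connector uses OAuth 2.0 and passes space-delimited scopes in the authorization URL's `scope` parameter. The URL, scope names, and function are hypothetical.

```python
from urllib.parse import parse_qs, urlsplit


def unexpected_scopes(authorize_url: str, expected: set[str]) -> list[str]:
    """Return the requested scopes that aren't in the expected set."""
    query = parse_qs(urlsplit(authorize_url).query)
    # Assumption: OAuth 2.0 style scopes, separated by spaces.
    # parse_qs decodes both "+" and "%20" to a space.
    requested = {
        scope for value in query.get("scope", []) for scope in value.split()
    }
    return sorted(requested - expected)


# Hypothetical request from a connector you expect to be read-only.
url = (
    "https://auth.example.com/authorize"
    "?client_id=demo&scope=notes.read+notes.delete"
)
extra = unexpected_scopes(url, expected={"notes.read"})
print(extra)  # ['notes.delete']
```

An empty result doesn't prove the access is narrow. If the request omits `scope`, the authorization server may apply a default, so read the consent screen too.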

For more, see [security and privacy](/docs/connectors/custom/add-unlisted#security-and-privacy) for custom connectors.

## List your own connector

If you build connectors and want yours in the directory, start with the [connector pre-submission checklist](/docs/connectors/building/review-criteria) and then [submit your connector](/docs/connectors/building/submission).

When you submit a server, Anthropic scans it automatically for policy compliance and, by default, approves it as a Community connector, which you then [publish](/docs/connectors/building/submission#after-you-submit). Anthropic may then escalate listings flagged as highly useful to Claude users to Verified review. Verified review is slower and more hands-on: reviewers run a functional test of each tool. Listings are assessed for escalation automatically, and there's no separate application for the **Verified** label.
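
The path from submission to Verified can be sketched as a small state machine that shows who takes each step. The state, event, and actor names are hypothetical. The sketch follows the default order above, in which you publish and Anthropic may then escalate, and it leaves out rejection paths, which this page doesn't describe. It also leaves out listings that use an option under **Users connect to different URLs**, which can be published only once they have the **Verified** label.

```python
# Hypothetical names: (state, event) -> (actor who takes the step, next state).
TRANSITIONS = {
    ("submitted", "pass_scan"): ("anthropic", "approved_community"),
    ("approved_community", "publish"): ("developer", "published_community"),
    ("published_community", "escalate"): ("anthropic", "verified_review"),
    ("verified_review", "pass_review"): ("anthropic", "verified"),
}


def advance(state: str, event: str, actor: str) -> str:
    """Return the next state, or raise if the step isn't allowed."""
    if (state, event) not in TRANSITIONS:
        raise ValueError(f"{event!r} isn't valid from {state!r}")
    required_actor, next_state = TRANSITIONS[(state, event)]
    if actor != required_actor:
        raise PermissionError(f"only {required_actor} can {event}")
    return next_state


state = advance("submitted", "pass_scan", "anthropic")
state = advance(state, "publish", "developer")
print(state)  # published_community

# A developer can't start Verified review.
try:
    advance(state, "escalate", "developer")
except PermissionError as error:
    print(error)  # only anthropic can escalate
```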

## Related resources

* [Connectors Directory](/docs/connectors/directory): browse and connect Verified and Community connectors
* [Custom connectors](/docs/connectors/custom/add-unlisted#add-a-connector-by-url): add a connector by URL, and the security and privacy guidance that applies
* [Publish to the directory](/docs/directory/publish): the developer's overview of submitting a connector or plugin